# Tasks
Source: https://modelcontextprotocol.io/extensions/tasks/overview

Asynchronous task execution for long-running MCP operations

The [ext-tasks repository](https://github.com/modelcontextprotocol/ext-tasks) contains the full specification and documentation for MCP Tasks.

Not every tool call returns instantly. Some operations, such as CI pipelines,
batch processing, and human approvals, take seconds, minutes, or longer. MCP
Tasks let servers return a durable handle instead of blocking, so clients can
poll for progress, provide input when needed, and retrieve the final result
even after reconnecting.

## Why not just block?

You could hold the connection open until the work finishes, but Tasks offer
several things that blocking cannot:

* **No long-lived connections.** Blocking ties up a connection for the duration
  of the operation. Many clients and transport intermediaries impose timeouts
  that make this impractical beyond a few seconds.
* **Crash resilience.** A task ID is a durable handle. If the client
  disconnects or restarts, it can resume polling with the same ID.
* **Progress visibility.** Tasks carry status metadata (`working`,
  `input_required`, `completed`, `failed`, `cancelled`) and optional status
  messages, giving clients visibility into progress.
* **Mid-flight interaction.** When a task needs input (e.g., an elicitation for
  user confirmation), it moves to `input_required` and surfaces the request.
  The client responds via `tasks/update`, so no second connection or
  unsolicited server-to-client message is required.
* **Server-directed.** The server decides per request whether to create a task.
  Clients opt in through a single extension capability and handle whichever
  result shape arrives. There is no per-tool warmup and no separate flag for
  requesting a task on a given call.

## How Tasks work

Tasks extend the standard request flow. When a server decides a request will be
long-running, it returns a task handle instead of the final result. The client
polls for completion.

1. **Capability negotiation.** The client includes
   `io.modelcontextprotocol/tasks` in its per-request capabilities. The server
   advertises the same extension in its own `server/discover` capabilities.

2. **Task creation.** In response to a supported request, the server returns a
   `CreateTaskResult` (identified by `resultType: "task"`) containing a `taskId`,
   initial status, TTL, and suggested polling interval. The task is durably
   created before the response is sent.

3. **Polling.** The client calls `tasks/get` with the `taskId`. The response
   carries the current status, plus the final result (on `completed`) or error
   (on `failed`).

4. **Mid-flight input.** If the task moves to `input_required`, the `tasks/get`
   response includes an `inputRequests` map with elicitations or other server
   requests. The client fulfills these via `tasks/update`.

5. **Completion.** When the status reaches `completed`, the `result` field
   contains what the original request would have returned synchronously. If the
   status is `failed`, the `error` field contains the JSON-RPC error.

6. **Cancellation.** The client can send `tasks/cancel` at any time.
   Cancellation is cooperative: the server acknowledges the request but is not
   obligated to stop the work.

```mermaid
sequenceDiagram
    participant Client
    participant Server

    Client->>Server: tools/call (with tasks capability)
    Server-->>Client: CreateTaskResult (taskId, status: working)

    loop Poll until terminal
        Client->>Server: tasks/get (taskId)
        Server-->>Client: Task (status: working)
    end

    Note over Client,Server: Server needs user input
    Client->>Server: tasks/get (taskId)
    Server-->>Client: Task (status: input_required, inputRequests)
    Client->>Server: tasks/update (taskId, inputResponses)
    Server-->>Client: ack

    loop Poll until terminal
        Client->>Server: tasks/get (taskId)
        Server-->>Client: Task (status: working)
    end

    Client->>Server: tasks/get (taskId)
    Server-->>Client: Task (status: completed, result)
```
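
To make the diagram concrete, the sketch below spells out one possible sequence
of JSON-RPC messages. The method names come from this page, and the message
shapes follow the Tasks specification. The tool name `deploy`, the task ID, the
timestamps, the timing values, and the `confirm` key are illustrative.

```python
TASK_ID = "task-123"  # hypothetical task ID
META = {
    # Other `_meta` fields omitted.
    "io.modelcontextprotocol/clientCapabilities": {
        "extensions": {"io.modelcontextprotocol/tasks": {}}
    }
}
TASK = {"taskId": TASK_ID, "createdAt": "2025-11-25T10:30:00Z",
        "lastUpdatedAt": "2025-11-25T10:30:00Z",
        "ttlMs": 60000, "pollIntervalMs": 1000}


def request(msg_id: int, method: str, params: dict) -> dict:
    """Build a JSON-RPC request that declares the Tasks extension."""
    return {"jsonrpc": "2.0", "id": msg_id, "method": method,
            "params": {**params, "_meta": META}}


def response(msg_id: int, result: dict) -> dict:
    """Build a successful JSON-RPC response."""
    return {"jsonrpc": "2.0", "id": msg_id, "result": result}


# Task fields sit directly in `result`.
TRACE = [
    (request(1, "tools/call", {"name": "deploy", "arguments": {}}),
     response(1, {"resultType": "task", **TASK, "status": "working"})),
    (request(2, "tasks/get", {"taskId": TASK_ID}),
     response(2, {"resultType": "complete", **TASK, "status": "working"})),
    # The key, message and schema of the input request are sample data.
    (request(3, "tasks/get", {"taskId": TASK_ID}),
     response(3, {"resultType": "complete", **TASK, "status": "input_required",
                  "inputRequests": {"confirm": {
                      "method": "elicitation/create",
                      "params": {
                          "mode": "form",
                          "message": "Proceed with the deploy?",
                          "requestedSchema": {
                              "type": "object",
                              "properties": {"proceed": {"type": "boolean"}},
                              "required": ["proceed"]}}}}})),
    (request(4, "tasks/update", {
        "taskId": TASK_ID,
        "inputResponses": {"confirm": {"action": "accept",
                                       "content": {"proceed": True}}}}),
     response(4, {"resultType": "complete"})),  # empty result acts as the ack
    (request(5, "tasks/get", {"taskId": TASK_ID}),
     response(5, {"resultType": "complete", **TASK, "status": "working"})),
    (request(6, "tasks/get", {"taskId": TASK_ID}),
     response(6, {"resultType": "complete", **TASK, "status": "completed",
                  "result": {"content": [{"type": "text", "text": "done"}]}})),
]


def summarize(trace: list) -> list:
    """Pair each method with the returned status ("ack" if there is none)."""
    return [(req["method"], resp["result"].get("status", "ack"))
            for req, resp in trace]


for method, outcome in summarize(TRACE):
    print(method, outcome)
```

Every message after the first is an ordinary client-initiated request that
carries the `taskId`, which is why the sequence can resume on a new connection.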

## When to use Tasks

Tasks are a good fit when your use case involves:

**Long-running operations.** CI pipelines, batch data processing, or model
training jobs that take minutes or hours.

**Human-in-the-loop workflows.** Approval gates, review steps, or any operation
that pauses for user confirmation. The task moves to `input_required` and the
client presents the request.

**External job systems.** If your server wraps an API that already uses job IDs
(cloud deployments, async APIs, queued work), return a task when you create the
job and resolve it when the job completes.

**Unreliable connections.** Mobile clients, intermittent networks, or
environments where connections drop. Task IDs survive disconnects.

**Batch processing.** Operations that process many items (bulk imports, mass
updates) where partial progress is meaningful. Status messages report progress.
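
For the external job and batch cases, the server's work is mostly translation.
Here is a minimal sketch, assuming a hypothetical `Job` record with its own
state names. The state mapping and the choice of error code are assumptions.

```python
from dataclasses import dataclass
from typing import Optional


@dataclass
class Job:
    """Hypothetical record returned by an external job API."""
    state: str
    done: int
    total: int
    output: Optional[dict] = None
    error: Optional[str] = None


# Assumption: these job states and their mapping are illustrative.
STATUS_BY_JOB_STATE = {
    "queued": "working",
    "running": "working",
    "succeeded": "completed",
    "errored": "failed",
    "aborted": "cancelled",
}


def task_view(task_id: str, job: Job) -> dict:
    """Describe the job's current state as a task (timestamps and TTL omitted)."""
    status = STATUS_BY_JOB_STATE[job.state]
    task = {
        "taskId": task_id,
        "status": status,
        # `statusMessage` holds the optional progress text.
        "statusMessage": f"{job.done}/{job.total} items processed",
    }
    if status == "completed":
        task["result"] = job.output
    elif status == "failed":
        # -32603 is JSON-RPC's "Internal error"; using it here is a choice.
        task["error"] = {"code": -32603, "message": job.error}
    return task


print(task_view("task-123", Job("running", 40, 100))["statusMessage"])
# 40/100 items processed
```

Whether a job failure belongs under `failed` depends on what the synchronous
call would have returned. If it would have produced a normal result describing
the failure rather than a JSON-RPC error, `completed` may be the closer match.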

## Task lifecycle

| Status | Meaning |
| - | - |
| `working` | The operation is in progress. |
| `input_required` | The server needs client input before continuing. See `inputRequests`. |
| `completed` | The operation finished. The `result` field contains the final output. |
| `failed` | A JSON-RPC error occurred during execution. The `error` field has details. |
| `cancelled` | The operation was cancelled before finishing. Servers do not always honor `tasks/cancel`, so a cancellation request may not lead to this status. |

`completed`, `failed`, and `cancelled` are terminal: once a task reaches one of
them, its state does not change.
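
A server can enforce that rule with a small guard around status updates. This
is a minimal sketch: the `transition` helper is hypothetical, and it assumes a
non-terminal task may move to any status, which may be looser than the
specification allows.

```python
ACTIVE = frozenset({"working", "input_required"})
TERMINAL = frozenset({"completed", "failed", "cancelled"})


def transition(current: str, new: str) -> str:
    """Hypothetical guard: return `new` if the change is allowed, else raise."""
    if new not in ACTIVE | TERMINAL:
        raise ValueError(f"unknown status: {new}")
    if current in TERMINAL:
        raise ValueError(f"task is already {current}")
    # Assumption: any non-terminal status may move to any known status.
    return new


status = "working"
for next_status in ("input_required", "working", "completed"):
    status = transition(status, next_status)
print(status)  # completed
```

Routing every update through one guard keeps a late cancellation or a retried
worker from overwriting a result the client may already have read.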

## Notifications

Servers can push status updates via `notifications/tasks`. Clients opt
into these through the `subscriptions/listen` mechanism. Each notification
carries the full task state, eliminating the need for an extra `tasks/get`
round-trip.

Polling is the default. If a server supports notifications, clients can rely on
them instead of polling.
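
One way a client might combine the two mechanisms is to cache pushed state and
fall back to `tasks/get` when nothing is cached. In this sketch, `TaskCache` and
the `poll` callback are hypothetical, the subscription setup is omitted, and
the task state is assumed to sit directly in the notification's `params`.

```python
from typing import Callable

TERMINAL = frozenset({"completed", "failed", "cancelled"})


class TaskCache:
    """Hypothetical client-side cache fed by `notifications/tasks`."""

    def __init__(self) -> None:
        self._tasks: dict = {}

    def on_message(self, message: dict) -> bool:
        """Store pushed task state. Return False for unrelated messages."""
        if message.get("method") != "notifications/tasks":
            return False
        task = message["params"]  # assumption: params is the full task state
        self._tasks[task["taskId"]] = task
        return True

    def on_subscription_lost(self) -> None:
        """Drop entries that could now go stale; terminal states never change."""
        self._tasks = {task_id: task for task_id, task in self._tasks.items()
                       if task["status"] in TERMINAL}

    def get(self, task_id: str, poll: Callable[[str], dict]) -> dict:
        """Return pushed state if present, otherwise call `tasks/get` via poll."""
        cached = self._tasks.get(task_id)
        return cached if cached is not None else poll(task_id)


cache = TaskCache()
cache.on_message({"method": "notifications/tasks",
                  "params": {"taskId": "task-123", "status": "completed"}})
state = cache.get("task-123", lambda tid: {"taskId": tid, "status": "working"})
print(state["status"])  # completed
```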

## Implementation guide

### For MCP clients

To consume task-augmented responses, your client must:

**1. Declare support**

Include the extension in your client's per-request capabilities:

```jsonc
{
  "jsonrpc": "2.0",
  "id": 1,
  "method": "...",
  "params": {
    // Other fields...
    "_meta": {
      // Other fields...
      "io.modelcontextprotocol/clientCapabilities": {
        "extensions": {
          "io.modelcontextprotocol/tasks": {},
        },
      },
    },
  },
}
```
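
Because the capability travels with every request, it can help to add it in one
place. A minimal sketch follows; `declare_tasks` is a hypothetical helper, and
the tool name and extra `_meta` key in the usage lines are placeholders.

```python
import copy

CAPS_KEY = "io.modelcontextprotocol/clientCapabilities"
TASKS_EXT = "io.modelcontextprotocol/tasks"


def declare_tasks(params: dict) -> dict:
    """Hypothetical helper: return a copy of params that declares Tasks."""
    params = copy.deepcopy(params)  # leave the caller's dict untouched
    capabilities = params.setdefault("_meta", {}).setdefault(CAPS_KEY, {})
    # setdefault preserves other `_meta` fields and other extensions.
    capabilities.setdefault("extensions", {}).setdefault(TASKS_EXT, {})
    return params


# Placeholder tool name and `_meta` key.
params = declare_tasks({"name": "deploy", "_meta": {"example/trace": "abc"}})
print(params["_meta"][CAPS_KEY])
# {'extensions': {'io.modelcontextprotocol/tasks': {}}}
```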

**2. Handle polymorphic results**

When issuing a supported request (e.g., `tools/call`), be prepared to receive
either the standard result or a `CreateTaskResult` with `resultType: "task"`.
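
The branch can key off `resultType` alone. In this minimal sketch, `Immediate`,
`Pending`, `classify`, and the fallback interval are hypothetical, and the task
fields are assumed to sit directly in the result object.

```python
from dataclasses import dataclass
from typing import Union

DEFAULT_POLL_MS = 1000  # hypothetical fallback interval


@dataclass
class Immediate:
    """The server answered synchronously."""
    result: dict


@dataclass
class Pending:
    """The server returned a task handle that must be polled."""
    task_id: str
    poll_interval_ms: int


def classify(result: dict) -> Union[Immediate, Pending]:
    """Split a response's `result` into the two possible shapes."""
    if result.get("resultType") == "task":
        # Assumption: task fields sit directly in the result object.
        return Pending(result["taskId"],
                       result.get("pollIntervalMs", DEFAULT_POLL_MS))
    return Immediate(result)


print(classify({"resultType": "task", "taskId": "task-123",
                "status": "working", "pollIntervalMs": 500}))
# Pending(task_id='task-123', poll_interval_ms=500)
```

Since the server decides per request, the same tool may return either shape on
different calls, so the check belongs on every response.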

**3. Poll for completion**

Call `tasks/get` with the returned `taskId`, respecting the `pollIntervalMs`
value. Continue polling until the task reaches a terminal status (`completed`,
`failed`, or `cancelled`).
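
A polling loop might look like the sketch below. The `call` function (send a
request, return its `result`), the `on_input_required` hook, and the fallback
interval are hypothetical stand-ins for your transport and UI.

```python
import time
from typing import Callable

TERMINAL = frozenset({"completed", "failed", "cancelled"})


def poll_until_terminal(
    call: Callable[[str, dict], dict],          # hypothetical transport
    task: dict,
    on_input_required: Callable[[dict], None],  # hypothetical hook
    sleep: Callable[[float], None] = time.sleep,
) -> dict:
    """Poll `tasks/get` until the task reaches a terminal status."""
    task_id = task["taskId"]
    interval_ms = 1000  # hypothetical fallback if the server sends none
    while task["status"] not in TERMINAL:
        if task["status"] == "input_required":
            on_input_required(task)
        # Use the most recent interval the server suggested.
        interval_ms = task.get("pollIntervalMs", interval_ms)
        sleep(interval_ms / 1000)
        task = call("tasks/get", {"taskId": task_id})
    return task


# Scripted replies stand in for a server; delays are recorded, not slept.
replies = iter([{"status": "working"}, {"status": "completed", "result": {}}])
delays = []
final = poll_until_terminal(
    lambda method, params: next(replies),
    {"taskId": "task-123", "status": "working", "pollIntervalMs": 500},
    on_input_required=lambda task: None,
    sleep=delays.append,
)
print(final["status"], delays)  # completed [0.5, 0.5]
```

`input_required` is not terminal, so the loop keeps polling through it and the
hook may run more than once for the same task.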

**4. Handle input requests**

If the task status is `input_required`, read the `inputRequests` map, present
the requests to the user or model, and submit responses via `tasks/update`.
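
Consecutive polls can return the same `inputRequests` entry, so this sketch
tracks which keys it has answered to avoid prompting twice. The `ask` and `call`
callbacks and the request and response bodies are hypothetical, and the sketch
assumes a server does not reuse a key within one task.

```python
from typing import Callable


def answer_input_requests(
    task: dict,
    ask: Callable[[dict], dict],        # hypothetical: prompt the user or model
    call: Callable[[str, dict], dict],  # hypothetical: send a JSON-RPC request
    answered: set,
) -> int:
    """Answer new input requests and return how many were submitted."""
    if task["status"] != "input_required":
        return 0
    # Assumption: keys are unique for the lifetime of the task.
    responses = {key: ask(request)
                 for key, request in task.get("inputRequests", {}).items()
                 if key not in answered}
    if not responses:
        return 0
    call("tasks/update",
         {"taskId": task["taskId"], "inputResponses": responses})
    answered.update(responses)  # record keys only after the update is sent
    return len(responses)


sent = []
answered = set()
task = {"taskId": "task-123", "status": "input_required",
        "inputRequests": {"confirm": {"method": "elicitation/create"}}}


def record(method: str, params: dict) -> dict:
    """Stand-in transport that logs the request and returns an empty ack."""
    sent.append((method, params))
    return {}


for _ in range(2):  # the same state arrives on two polls
    print(answer_input_requests(task, lambda req: {"action": "accept"},
                                record, answered))
# 1
# 0
```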

**5. Persist task IDs**

Store task IDs durably so polling can resume after a client crash or restart.
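
Any durable store works. As one option, this sketch uses SQLite; the
`PendingTasks` class, table name, and file name are hypothetical.

```python
import os
import sqlite3
import tempfile


class PendingTasks:
    """Hypothetical durable list of task IDs that still need polling."""

    def __init__(self, path: str) -> None:
        self._db = sqlite3.connect(path)
        self._db.execute(
            "CREATE TABLE IF NOT EXISTS pending (task_id TEXT PRIMARY KEY)")
        self._db.commit()

    def remember(self, task_id: str) -> None:
        """Save the ID as soon as the CreateTaskResult arrives."""
        with self._db:  # commits on success
            self._db.execute(
                "INSERT OR IGNORE INTO pending VALUES (?)", (task_id,))

    def forget(self, task_id: str) -> None:
        """Remove the ID once its terminal state has been handled."""
        with self._db:
            self._db.execute(
                "DELETE FROM pending WHERE task_id = ?", (task_id,))

    def ids(self) -> list:
        """Return the IDs to resume polling."""
        rows = self._db.execute("SELECT task_id FROM pending ORDER BY task_id")
        return [row[0] for row in rows]

    def close(self) -> None:
        self._db.close()


with tempfile.TemporaryDirectory() as folder:
    path = os.path.join(folder, "tasks.db")
    store = PendingTasks(path)
    store.remember("task-123")
    store.close()

    store = PendingTasks(path)  # reopen, as a restarted client would
    resumed = store.ids()
    store.close()
print(resumed)  # ['task-123']
```

If the client talks to several servers, store which server issued each ID as
well, since polling has to go back to that server.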

### For MCP servers

To return tasks from your server:

**1. Advertise support**

Include the extension in your `server/discover` capabilities:

```jsonc
{
  "jsonrpc": "2.0",
  "id": 1,
  "result": {
    // Other fields...
    "capabilities": {
      "extensions": {
        "io.modelcontextprotocol/tasks": {},
      },
    },
  },
}
```

**2. Check client capabilities**

Before returning a `CreateTaskResult`, verify that the client included the
extension in its per-request capabilities. Never return a task to a client that
did not declare support.
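
A minimal sketch of the check, reading the same `_meta` path the client fills
in. The function name `client_supports_tasks` is hypothetical.

```python
CAPS_KEY = "io.modelcontextprotocol/clientCapabilities"
TASKS_EXT = "io.modelcontextprotocol/tasks"


def client_supports_tasks(request: dict) -> bool:
    """Hypothetical helper: did this request declare the Tasks extension?"""
    meta = request.get("params", {}).get("_meta", {})
    extensions = meta.get(CAPS_KEY, {}).get("extensions", {})
    # The declared value is an empty object, which is falsy in Python,
    # so test for the key rather than the value.
    return TASKS_EXT in extensions


declared = {"params": {"_meta": {CAPS_KEY: {"extensions": {TASKS_EXT: {}}}}}}
print(client_supports_tasks(declared))        # True
print(client_supports_tasks({"params": {}}))  # False
```

Capabilities arrive per request, so run the check on each request instead of
caching the answer from an earlier one.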

**3. Return CreateTaskResult**

When a request will be long-running, respond with `resultType: "task"` and a
`Task` object containing a unique `taskId`, initial status, `ttlMs`, and
`pollIntervalMs`. Create the task durably before you send the response, so the
client's first `tasks/get` can find it.
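
The ordering is the important part: commit first, respond second. This sketch
assumes a SQLite table, UUID task IDs, and placeholder timing values;
`create_task` is a hypothetical name.

```python
import sqlite3
import uuid
from datetime import datetime, timezone


def create_task(db: sqlite3.Connection, request_id: int,
                ttl_ms: int = 60000,         # placeholder value
                poll_interval_ms: int = 1000  # placeholder value
                ) -> dict:
    """Persist a new task, then build the JSON-RPC response for it."""
    task_id = str(uuid.uuid4())
    now = datetime.now(timezone.utc).isoformat()  # ISO 8601 timestamp
    with db:  # commits before the response below is built
        db.execute("INSERT INTO tasks (task_id, status, created_at) "
                   "VALUES (?, ?, ?)",
                   (task_id, "working", now))
    # Task fields sit directly in `result`.
    return {"jsonrpc": "2.0", "id": request_id, "result": {
        "resultType": "task",
        "taskId": task_id,
        "status": "working",
        "createdAt": now,
        "lastUpdatedAt": now,
        "ttlMs": ttl_ms,
        "pollIntervalMs": poll_interval_ms,
    }}


# ":memory:" keeps the demo self-contained; it is not durable, so a real
# server would use a file-backed or shared database.
db = sqlite3.connect(":memory:")
db.execute("CREATE TABLE tasks "
           "(task_id TEXT PRIMARY KEY, status TEXT, created_at TEXT)")
reply = create_task(db, request_id=1)
print(reply["result"]["resultType"], reply["result"]["status"])  # task working
```

If the insert fails, the exception propagates and no handle is returned, so the
client never holds an ID the server does not know.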

**4. Serve tasks/get**

Return the current task state on each poll. For terminal states, include the
`result` (on `completed`) or `error` (on `failed`) field.
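
A handler might attach the status-specific field as sketched below. The
in-memory `store`, its record layout, and the handler name are assumptions.

```python
# The extra field that accompanies each status, where there is one.
FIELD_BY_STATUS = {
    "completed": "result",
    "failed": "error",
    "input_required": "inputRequests",
}


def handle_tasks_get(store: dict, request: dict) -> dict:
    """Hypothetical handler: return the current state of one task."""
    task_id = request["params"]["taskId"]
    record = store.get(task_id)
    if record is None:
        # -32602 ("Invalid params") for an unknown task ID.
        return {"jsonrpc": "2.0", "id": request["id"],
                "error": {"code": -32602, "message": "Unknown task"}}
    task = {"resultType": "complete",
            "taskId": task_id, "status": record["status"],
            "createdAt": record["createdAt"],
            "lastUpdatedAt": record["lastUpdatedAt"],
            "ttlMs": record["ttlMs"],
            "pollIntervalMs": record["pollIntervalMs"]}
    extra = FIELD_BY_STATUS.get(record["status"])
    if extra is not None:
        task[extra] = record[extra]
    return {"jsonrpc": "2.0", "id": request["id"], "result": task}


# Hypothetical in-memory store holding one failed task.
store = {"task-123": {"status": "failed",
                      "createdAt": "2025-11-25T10:30:00Z",
                      "lastUpdatedAt": "2025-11-25T10:30:30Z",
                      "ttlMs": 60000,
                      "pollIntervalMs": 1000,
                      "error": {"code": -32603, "message": "boom"}}}
reply = handle_tasks_get(store, {"id": 2, "params": {"taskId": "task-123"}})
print(reply["result"]["status"], reply["result"]["error"]["code"])
# failed -32603
```

In this sketch a `failed` task is still a successful `tasks/get` response: the
operation's error is reported inside the task, not as the poll's own error.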

**5. Handle tasks/update**

Accept `inputResponses` keyed to outstanding `inputRequests`. Acknowledge with
an empty result. Ignore responses for unknown or already-satisfied keys.
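
Removing each key as it is satisfied handles unknown keys and retries with the
same check. In this sketch the task record, its `received` map, the handler
name, and the return to `working` once nothing is outstanding are assumptions.

```python
def handle_tasks_update(task: dict, request: dict) -> dict:
    """Hypothetical handler: apply input responses and acknowledge."""
    outstanding = task["inputRequests"]
    for key, answer in request["params"].get("inputResponses", {}).items():
        if key in outstanding:  # unknown or already-satisfied keys are skipped
            del outstanding[key]
            task["received"][key] = answer  # hypothetical server-side record
    # Assumption: resume once every outstanding request has an answer.
    if task["status"] == "input_required" and not outstanding:
        task["status"] = "working"
    return {"jsonrpc": "2.0", "id": request["id"],
            "result": {"resultType": "complete"}}


task = {"status": "input_required", "received": {},
        "inputRequests": {"confirm": {"method": "elicitation/create"}}}
ack = handle_tasks_update(task, {"id": 4, "params": {
    "taskId": "task-123",
    "inputResponses": {"confirm": {"action": "accept"},
                       "stray": {"action": "accept"}}}})
print(task["status"], list(task["received"]))  # working ['confirm']
```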

**6. Handle tasks/cancel**

Acknowledge cancellation requests with an empty result. Honor them when
possible, but cancellation is cooperative — the task may still reach a
non-`cancelled` terminal status.
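
One common way to implement cooperative cancellation is a flag that the worker
checks between units of work. `TaskRecord`, `run`, and the handler name are
hypothetical, and checking once per item is an assumption about where stopping
is safe.

```python
import threading
from dataclasses import dataclass, field
from typing import Callable, Iterable


@dataclass
class TaskRecord:
    """Hypothetical server-side task state."""
    status: str = "working"
    cancel_requested: threading.Event = field(default_factory=threading.Event)


def handle_tasks_cancel(task: TaskRecord, request_id: int) -> dict:
    """Record the intent and acknowledge; the status is left to the worker."""
    task.cancel_requested.set()
    return {"jsonrpc": "2.0", "id": request_id,
            "result": {"resultType": "complete"}}


def run(task: TaskRecord, items: Iterable[int],
        process: Callable[[int], None]) -> None:
    """Process items, checking for cancellation before each one."""
    for item in items:
        # Assumption: it is safe to stop between items.
        if task.cancel_requested.is_set():
            task.status = "cancelled"
            return
        process(item)
    task.status = "completed"


def final_status(cancel_during: int) -> str:
    """Run three items, sending a cancel while one of them is in progress."""
    task = TaskRecord()

    def process(item: int) -> None:
        if item == cancel_during:
            handle_tasks_cancel(task, request_id=7)

    run(task, [1, 2, 3], process)
    return task.status


print(final_status(1))  # cancelled
print(final_status(3))  # completed
```

The second run shows the race: the cancel arrives during the last item, gets
acknowledged, and the task still completes.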

## Client support

> [!NOTE]
>
> MCP Tasks is an extension to the [core MCP specification](/specification/latest). Host
> support varies by client.

See the [client matrix](/extensions/client-matrix) for extension support across
clients. Task support requires explicit opt-in from both client and server.

## Specification

The Tasks extension is specified in the [ext-tasks repository](https://github.com/modelcontextprotocol/ext-tasks). It uses the standard MCP [extension negotiation](/extensions/overview#negotiation) mechanism: clients declare support in the `extensions` field of the `io.modelcontextprotocol/clientCapabilities` they send in each request's `_meta`, and servers advertise theirs in the capabilities returned by [`server/discover`](/specification/draft/server/discover).